# Extension Support Matrix
Source: https://modelcontextprotocol.io/extensions/client-matrix

Which MCP clients implement which official extensions

This matrix shows which MCP clients support each [official extension](/extensions/overview). Extensions are always opt-in: a client uses an extension only if both the client and the server declare support for it in the `extensions` field of their [capabilities](/extensions/overview#negotiation).
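
The opt-in rule amounts to a set intersection, which the minimal sketch below illustrates. It assumes that `extensions` is an object keyed by extension identifier, with empty objects as placeholder values; `negotiated_extensions` is a hypothetical helper, not part of any MCP SDK.

```python
def negotiated_extensions(client_caps: dict, server_caps: dict) -> set[str]:
    """Hypothetical helper: return the identifiers both sides declared."""
    # Assumption: `extensions` maps each extension identifier to an object.
    # A missing field is treated as "no extensions declared".
    client_exts = client_caps.get("extensions", {})
    server_exts = server_caps.get("extensions", {})
    return set(client_exts) & set(server_exts)


# Illustrative capabilities; the empty objects are placeholder values.
client_caps = {
    "extensions": {
        "io.modelcontextprotocol/ui": {},
        "io.modelcontextprotocol/tasks": {},
    }
}
server_caps = {
    "extensions": {
        "io.modelcontextprotocol/tasks": {},
        "io.modelcontextprotocol/events": {},
    }
}

active = negotiated_extensions(client_caps, server_caps)
print(sorted(active))  # ['io.modelcontextprotocol/tasks']
```

In this example only Tasks is usable: the client alone declares MCP Apps and the server alone declares Events, so neither is used.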

> [!NOTE]
>
> This list is maintained by the community. If you notice any inaccuracies or would like to add or update information, please [submit a pull request](https://github.com/modelcontextprotocol/modelcontextprotocol/pulls).

## Extension overview

| Extension | Identifier | Description |
| - | - | - |
| [MCP Apps](/extensions/apps/overview) | `io.modelcontextprotocol/ui` | Interactive HTML interfaces rendered inline in the conversation |
| [OAuth Client Credentials](/extensions/auth/oauth-client-credentials) | `io.modelcontextprotocol/oauth-client-credentials` | Machine-to-machine auth without interactive user login |
| [Enterprise-Managed Authorization](/extensions/auth/enterprise-managed-authorization) | `io.modelcontextprotocol/enterprise-managed-authorization` | Centralized access control via an enterprise identity provider (IdP) |
| [Skills over MCP](/extensions/skills/overview) | `io.modelcontextprotocol/skills` | Discover skills and read their instructions and supporting files |
| [Tasks](/extensions/tasks/overview) | `io.modelcontextprotocol/tasks` | Asynchronous task execution for long-running operations |
| [Events](/extensions/events/overview) | `io.modelcontextprotocol/events` | Subscribe to upstream events and receive them by poll, push or webhook |

## Support matrix

### Host applications

Apps where people use MCP servers directly, such as chat assistants, IDEs and coding agents.

| Client | [MCP Apps](/extensions/apps/overview) | [Client Credentials](/extensions/auth/oauth-client-credentials) | [Enterprise Auth](/extensions/auth/enterprise-managed-authorization) | [Skills](/extensions/skills/overview) | [Tasks](/extensions/tasks/overview) | [Events](/extensions/events/overview) |
| - | :-: | :-: | :-: | :-: | :-: | :-: |
| [Claude (web)](https://claude.ai) | | | | | | |
| [Claude Desktop](https://claude.ai/download) | | | | | | |
| [Claude Code](https://claude.com/claude-code) | | | | | | [Poll, push](https://code.claude.com/docs/en/mcp#mcp-events) |
| [VS Code GitHub Copilot](https://code.visualstudio.com/) | | | | | | |
| [Microsoft 365 Copilot](https://www.microsoft.com/microsoft-365-copilot) | | | | | | |
| [Goose](https://block.github.io/goose/) | | | | | | |
| [ChatGPT](https://chatgpt.com/) | | | | [Partial](https://developers.openai.com/plugins/build/mcp-server#import-skills-from-the-mcp-server) | | [Webhook](https://developers.openai.com/plugins/build/mcp-events) |
| [Cursor](https://cursor.com/) | | | | | | |
| [Kiro](https://kiro.dev/) | [Partial](https://github.com/kirodotdev/KiroCrew/blob/main/src/kiro_crew/docs/mcp-apps.md) | | | | | |
| [Glean](https://www.glean.com/) | | | | | | |
| [OpenCode](https://opencode.ai/) | | | | | | [Push](https://github.com/anomalyco/opencode/pull/65271) |
| [Hermes Agent](https://github.com/NousResearch/hermes-agent) | | | | | | [Webhook](https://hermes-agent.nousresearch.com/docs/user-guide/features/mcp) |
| [OpenClaw](https://github.com/openclaw/openclaw) | | | | | | [Webhook](https://docs.openclaw.ai/automation/mcp-events) |
| [Paperclip](https://paperclip.ing) | | | | | | |
| [Cherry Studio](https://cherryai.com) | [Partial](https://github.com/CherryHQ/cherry-studio/releases/tag/v2.2.5) | | | [Partial](https://github.com/CherryHQ/cherry-studio/pull/22382) | | |
| [Docker Agent](https://github.com/docker/docker-agent) | | | | | | [Push](https://github.com/docker/docker-agent/blob/main/docs/configuration/tools/index.md#experimental-mcp-events) |

### Developer tools

Tools for building, testing and debugging MCP servers.

| Client | [MCP Apps](/extensions/apps/overview) | [Client Credentials](/extensions/auth/oauth-client-credentials) | [Enterprise Auth](/extensions/auth/enterprise-managed-authorization) | [Skills](/extensions/skills/overview) | [Tasks](/extensions/tasks/overview) | [Events](/extensions/events/overview) |
| - | :-: | :-: | :-: | :-: | :-: | :-: |
| [Postman](https://postman.com) | | | | | | |
| [MCPJam](https://www.mcpjam.com/) | | | | | | |
| [MCP Inspector](https://github.com/modelcontextprotocol/inspector) | | | | | | |
| [mcpc MCP CLI](https://github.com/apify/mcpc) | | | | | | |

### Frameworks and SDKs

Libraries for building your own MCP client or agent.

| Client | [MCP Apps](/extensions/apps/overview) | [Client Credentials](/extensions/auth/oauth-client-credentials) | [Enterprise Auth](/extensions/auth/enterprise-managed-authorization) | [Skills](/extensions/skills/overview) | [Tasks](/extensions/tasks/overview) | [Events](/extensions/events/overview) |
| - | :-: | :-: | :-: | :-: | :-: | :-: |
| [MCP TypeScript SDK](https://github.com/modelcontextprotocol/typescript-sdk) | [Via ext-apps](https://github.com/modelcontextprotocol/ext-apps/blob/v2.2.0/src/app-bridge.ts) | | | | | |
| [MCP Python SDK](https://github.com/modelcontextprotocol/python-sdk) | | | | | | |
| [MCP C# SDK](https://github.com/modelcontextprotocol/csharp-sdk) | | | | | | |
| [MCP Go SDK](https://github.com/modelcontextprotocol/go-sdk) | | [Partial](https://github.com/modelcontextprotocol/go-sdk/blob/v1.9.1/auth/extauth/client_credentials.go) | | | | |
| [MCP Rust SDK](https://github.com/modelcontextprotocol/rust-sdk) | | | | | | |
| [MCP Ruby SDK](https://github.com/modelcontextprotocol/ruby-sdk) | | | | | | |
| [MCP Swift SDK](https://github.com/modelcontextprotocol/swift-sdk) | [Partial](https://github.com/modelcontextprotocol/swift-sdk/blob/1.0.0/design/apps.md) | | | | | |
| [MCP Java SDK](https://github.com/modelcontextprotocol/java-sdk) | | | | | | |
| [MCP PHP SDK](https://github.com/modelcontextprotocol/php-sdk) | | | | | | |
| [MCP Kotlin SDK](https://github.com/modelcontextprotocol/kotlin-sdk) | | | | | | |
| [fast-agent](https://github.com/evalstate/fast-agent) | | | | | | [Poll, push](https://github.com/evalstate/fast-agent/blob/main/docs/docs/mcp/events.md) |
| [mcp-use](https://github.com/mcp-use/mcp-use) | | | | | | [Poll, webhook](https://github.com/mcp-use/mcp-use/pull/3211) |
| [Eve](https://github.com/vercel/eve) | | | | | | [Webhook](https://github.com/vercel/eve/blob/main/docs/connections/mcp.mdx) |
| [Mastra](https://mastra.ai/) | | | | | | |
| [FastMCP](https://gofastmcp.com/) | | | | | | |
| [Microsoft Agent Framework](https://github.com/microsoft/agent-framework) | | | | [Partial](https://github.com/microsoft/agent-framework/pull/10275) | [Partial](https://github.com/microsoft/agent-framework/tree/main/dotnet/samples/02-agents/ModelContextProtocol/Agent_MCP_LongRunningTask_Client) | |
| [Strands Agents](https://github.com/strands-agents/harness-sdk) | | [Partial](https://github.com/strands-agents/harness-sdk/blob/main/strands-py/src/strands/tools/mcp/mcp_types.py) | | | | |

### Platforms and gateways

Platforms that manage or route connections between MCP clients and servers.

| Client | [MCP Apps](/extensions/apps/overview) | [Client Credentials](/extensions/auth/oauth-client-credentials) | [Enterprise Auth](/extensions/auth/enterprise-managed-authorization) | [Skills](/extensions/skills/overview) | [Tasks](/extensions/tasks/overview) | [Events](/extensions/events/overview) |
| - | :-: | :-: | :-: | :-: | :-: | :-: |
| [Archestra.AI](https://www.archestra.ai/) | | | | | | |
| [agentgateway](https://agentgateway.dev/) | | | | | | |
| [ToolHive](https://github.com/stacklok/toolhive) | | | | | | |
| [Kody](https://kody.codes) | | | | | | Poll, webhook |

> [!NOTE]
>
> Events has three delivery modes: poll, push and webhook. An Events entry that names modes means the client supports only those modes; a check means it supports all three. Most of these implementations were built before SEP-3415 reached Final status and track the draft specification.
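
One way to use the Events column is to see which clients share a delivery mode with a given server. The sketch below copies four entries from the tables above. The function names and the `"check"` string (a stand-in for a check mark) are hypothetical, and the code only interprets the matrix; it does not model the protocol.

```python
ALL_MODES = frozenset({"poll", "push", "webhook"})


def supported_modes(cell: str) -> frozenset[str]:
    """Hypothetical helper: turn an Events cell into a set of modes."""
    text = cell.strip().lower()
    if text == "check":  # Assumption: stand-in for a check mark.
        return ALL_MODES
    # Split a list such as "poll, push"; an empty cell yields an empty set.
    return frozenset(part.strip() for part in text.split(",") if part.strip())


def clients_sharing_a_mode(entries: dict[str, str], offered: set[str]) -> list[str]:
    """Hypothetical helper: clients that support at least one offered mode."""
    return sorted(
        name for name, cell in entries.items() if supported_modes(cell) & offered
    )


# Entries copied from the Events column.
events = {
    "Claude Code": "Poll, push",
    "ChatGPT": "Webhook",
    "OpenCode": "Push",
    "Kody": "Poll, webhook",
}

print(clients_sharing_a_mode(events, {"push"}))  # ['Claude Code', 'OpenCode']
```

Among these four clients, no single mode is shared by all of them, but push and webhook together cover every one.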

> [!NOTE]
>
> Auth extension support (OAuth Client Credentials and Enterprise-Managed Authorization) is tracked separately from the core MCP authorization features. Check each extension's specification and the [ext-auth repository](https://github.com/modelcontextprotocol/ext-auth) for the latest implementation status.

## Adding extension support to your client

If you're building an MCP client and want to support an extension:

1. Review the extension specification (e.g., in the [ext-auth](https://github.com/modelcontextprotocol/ext-auth) or [ext-apps](https://github.com/modelcontextprotocol/ext-apps) repository)
2. Declare support in the `extensions` field of the `io.modelcontextprotocol/clientCapabilities` object that your client sends in each request's `_meta`, and read the server's `extensions` from its [`server/discover`](/specification/draft/server/discover) response
3. Implement the extension's protocol requirements
4. Submit a pull request to update this matrix
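
Step 2 can be sketched with plain JSON-RPC messages, without an SDK. The sketch assumes that `_meta` sits under the request's `params`, that the `server/discover` result exposes `capabilities.extensions`, and that empty objects are acceptable placeholder values. Both helpers and the sample response are hypothetical, and any other fields the specification requires are omitted, so check the exact shapes against the linked `server/discover` page.

```python
import json

CAPS_KEY = "io.modelcontextprotocol/clientCapabilities"


def with_client_extensions(request: dict, extensions: list[str]) -> dict:
    """Hypothetical helper: return a copy of `request` declaring extensions."""
    # Copy each level that changes so the caller's request is not mutated.
    params = dict(request.get("params", {}))
    meta = dict(params.get("_meta", {}))  # Assumption: `_meta` is in `params`.
    caps = dict(meta.get(CAPS_KEY, {}))
    # Assumption: an empty object is a valid value for each identifier.
    caps["extensions"] = {ext: {} for ext in extensions}
    meta[CAPS_KEY] = caps
    params["_meta"] = meta
    return {**request, "params": params}


def server_extensions(response: dict) -> set[str]:
    """Hypothetical helper: read identifiers from a discover response."""
    # Assumption: the result nests them under `capabilities.extensions`.
    capabilities = response["result"].get("capabilities", {})
    return set(capabilities.get("extensions", {}))


supported = ["io.modelcontextprotocol/skills", "io.modelcontextprotocol/tasks"]
request = with_client_extensions(
    {"jsonrpc": "2.0", "id": 1, "method": "server/discover"}, supported
)
print(json.dumps(request, indent=2))

# Hypothetical response, trimmed to the field this sketch reads.
response = {
    "jsonrpc": "2.0",
    "id": 1,
    "result": {"capabilities": {"extensions": {"io.modelcontextprotocol/tasks": {}}}},
}
usable = set(supported) & server_extensions(response)
print(sorted(usable))  # ['io.modelcontextprotocol/tasks']
```

Because the capabilities travel in each request's `_meta`, it may be simplest to apply a helper like this in the single code path that sends requests, so no request goes out without the declaration.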

See [Extensions Overview](/extensions/overview#negotiation) for details on the capability negotiation mechanism.