# Extensions Overview
Source: https://modelcontextprotocol.io/extensions/overview

Optional extensions to the Model Context Protocol

# MCP Extensions

MCP extensions are optional additions to the specification that define capabilities beyond the core protocol. Extensions enable functionality that may be modular (e.g., distinct features like authentication), specialized (e.g., industry-specific logic), or experimental (e.g., features being incubated for potential core inclusion).

Each extension has a unique *extension identifier* in the format `{vendor-prefix}/{extension-name}` (e.g., `io.modelcontextprotocol/oauth-client-credentials`). Identifiers follow the same rules as [`_meta` keys](/specification/draft/basic/index#_meta), except that the prefix is mandatory. Official extensions use the `io.modelcontextprotocol` vendor prefix.

> [!TIP]
>
> If you're building a third-party extension, use a reversed domain name you own as the vendor prefix to avoid collisions (similar to Java package naming). For example, a company owning `example.com` would use `com.example/` as their prefix (e.g., `com.example/my-extension`).
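
As a minimal sketch, an identifier can be built from a domain you own and checked before use. The helper names are hypothetical, and the regular expressions are an assumed approximation of the `_meta` key rules, so defer to the specification for the exact grammar.

```python
import re

# Assumed approximation of the `_meta` key rules, not the normative grammar:
# prefix labels start with a letter and end with a letter or digit.
_LABEL = r"[A-Za-z](?:[A-Za-z0-9-]*[A-Za-z0-9])?"
# Names start and end with a letter or digit; '-', '_' and '.' may appear inside.
_NAME = r"[A-Za-z0-9](?:[A-Za-z0-9._-]*[A-Za-z0-9])?"
_IDENTIFIER = re.compile(rf"{_LABEL}(?:\.{_LABEL})*/{_NAME}")


def is_valid_identifier(identifier: str) -> bool:
    """Hypothetical helper: True if the string looks like `{prefix}/{name}`."""
    return _IDENTIFIER.fullmatch(identifier) is not None


def make_identifier(domain: str, name: str) -> str:
    """Hypothetical helper: reverse the domain labels and append the name."""
    prefix = ".".join(reversed(domain.split(".")))
    identifier = f"{prefix}/{name}"
    if not is_valid_identifier(identifier):
        raise ValueError(f"invalid extension identifier: {identifier}")
    return identifier


print(make_identifier("example.com", "my-extension"))  # com.example/my-extension
```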

## Extension Lifecycle

Every extension is at one of three stages, and may later be promoted into the core specification. The stage decides which changes are allowed, who approves them, and what implementers can expect. For full details, see [SEP-3392: Extension Lifecycle](/seps/3392-extension-lifecycle).

| Stage | Protocol changes | Changes approved by | Entry | What implementers can expect |
| - | - | - | - | - |
| **Experimental** | Any change, at any time, without notice | Extension Maintainer | An Extension Maintainer adds it, or any Maintainer creates an `experimental-ext-` repository | Nothing. The design may change or disappear. |
| **Beta** | Any change, with breaking changes expected to be rare | Extension Maintainer | Extensions Track SEP | Real usage is welcome. Breaking changes are documented. |
| **Stable** | Only with a new core protocol revision | Extension Maintainer | Second Extensions Track SEP | Behavior is fixed within a protocol revision. |

An extension starts as Experimental and must pass through Beta, unless the Core Maintainers waive that requirement by a recorded vote. From Beta, it either becomes Stable or is promoted into the core specification by a Standards Track SEP. A Stable extension can also be promoted to core later. Each Beta extension states its intended destination (Stable or Core), and that destination may change while the extension is in Beta.

An extension's identifier does not change when its stage changes.
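
The lifecycle can be sketched as a small state machine. The names are hypothetical, `CORE` is modeled as a destination only for convenience, and the sketch covers only the ordinary moves, not a waiver of the Beta requirement.

```python
from enum import Enum


class Stage(Enum):
    """Hypothetical model of the lifecycle; CORE is a destination, not a stage."""
    EXPERIMENTAL = "experimental"
    BETA = "beta"
    STABLE = "stable"
    CORE = "core"


# Ordinary moves, mapped to the kind of SEP each one needs.
TRANSITIONS = {
    (Stage.EXPERIMENTAL, Stage.BETA): "Extensions Track SEP",
    (Stage.BETA, Stage.STABLE): "Second Extensions Track SEP",
    (Stage.BETA, Stage.CORE): "Standards Track SEP",
    (Stage.STABLE, Stage.CORE): "Standards Track SEP",
}


def can_move(source: Stage, target: Stage) -> bool:
    """Return True if moving from source to target is an ordinary move."""
    return (source, target) in TRANSITIONS
```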

## Official Extension Repositories

Official extensions live in the [Model Context Protocol GitHub organization](https://github.com/modelcontextprotocol/), in repositories with the `ext-` prefix. One repository can hold several related extensions at different stages. Within a repository, the directory that holds an extension's specification shows its stage: `specification/experimental/`, `specification/beta/`, or `specification/stable/`. Extensions that have been promoted to the core specification or have ended move to `specification/archived/`.

Repositories that predate the lifecycle are still moving to this layout, so the tables below are the reference for each extension's current stage.

### MCP Authorization Extensions

> [modelcontextprotocol/ext-auth](https://github.com/modelcontextprotocol/ext-auth)
>
> Extensions for supplementary authorization mechanisms beyond the core specification.

| Extension | Stage | Description |
| - | - | - |
| [OAuth Client Credentials](/extensions/auth/oauth-client-credentials) | Stable | OAuth 2.0 client credentials flow for machine-to-machine authentication. |
| [Enterprise-Managed Authorization](/extensions/auth/enterprise-managed-authorization) | Stable | Framework for enterprise environments requiring centralized access control. |

### MCP Apps

> [modelcontextprotocol/ext-apps](https://github.com/modelcontextprotocol/ext-apps)
>
> Extensions for interactive UI elements in conversational MCP clients.

| Extension | Stage | Description |
| - | - | - |
| [MCP Apps](/extensions/apps/overview) | Stable | Allows MCP servers to display interactive UI elements (charts, forms, video players) inline within conversations. |

To get started building MCP Apps, see the [quickstart guide](/extensions/apps/build#getting-started) or read the full [MCP Apps documentation](https://apps.extensions.modelcontextprotocol.io/api/documents/Quickstart.html).

### MCP Tasks

> [modelcontextprotocol/ext-tasks](https://github.com/modelcontextprotocol/ext-tasks)
>
> Extensions for long-running operations.

| Extension | Stage | Description |
| - | - | - |
| [MCP Tasks](/extensions/tasks/overview) | Beta, to Core | Asynchronous task execution for long-running operations, with polling, mid-flight input, and durable handles. |

### Skills over MCP

> [modelcontextprotocol/ext-skills](https://github.com/modelcontextprotocol/ext-skills)
>
> Discover and read Agent Skills from MCP servers.

| Extension | Stage | Description |
| - | - | - |
| [Skills over MCP](/extensions/skills/overview) | Beta, destination not yet stated | Discover workflow instructions and read supporting files through MCP resources. |

See the [Skills overview](/extensions/skills/overview) to get started and the [client matrix](/extensions/client-matrix) for implementation support.

### MCP Server Cards

> [modelcontextprotocol/ext-server-card](https://github.com/modelcontextprotocol/ext-server-card)
>
> HTTP discovery of MCP server metadata.

| Extension | Stage | Description |
| - | - | - |
| [Server Cards](/seps/2127-mcp-server-cards) | Beta, destination not yet stated | Lets clients discover a server's metadata before connecting to it. |

### MCP Events

> [modelcontextprotocol/ext-events](https://github.com/modelcontextprotocol/ext-events)
>
> Subscriptions to events in upstream systems.

| Extension | Stage | Description |
| - | - | - |
| [Events](/extensions/events/overview) | Beta, destination not yet stated | Subscribe to upstream events and receive them by polling, push, or webhook. |

## Experimental Extensions

Experimental extensions provide an incubation pathway for [Working Groups and Interest Groups](/community/working-interest-groups) to prototype ideas and collaborate on extension concepts before or alongside a SEP.

An Experimental extension lives either under `specification/experimental/` in an existing `ext-` repository, or in its own repository with the `experimental-ext-` prefix (e.g., `experimental-ext-interceptors`). Everything in an `experimental-ext-` repository is Experimental.
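
These naming and directory conventions can be combined into a rough stage lookup. The `infer_stage` helper and the example paths are hypothetical, and the result is only a hint because older repositories may not follow the layout yet.

```python
from pathlib import PurePosixPath
from typing import Optional

STAGE_DIRS = {"experimental", "beta", "stable", "archived"}


def infer_stage(repo: str, spec_path: str) -> Optional[str]:
    """Hypothetical helper: guess a stage from the repository name and path."""
    # Everything in an experimental-ext- repository is Experimental.
    if repo.startswith("experimental-ext-"):
        return "experimental"
    parts = PurePosixPath(spec_path).parts
    # In an ext- repository, the directory under specification/ names the stage.
    if (repo.startswith("ext-") and len(parts) >= 2
            and parts[0] == "specification" and parts[1] in STAGE_DIRS):
        return parts[1]
    # Unknown layout, e.g. a repository that predates the lifecycle.
    return None


# Hypothetical repository and path.
print(infer_stage("ext-example", "specification/beta/my-extension.md"))  # beta
```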

The following repositories hold Experimental work:

| Repository | Description |
| - | - |
| [experimental-ext-interceptors](https://github.com/modelcontextprotocol/experimental-ext-interceptors) | Intercepting, validating, and transforming operations such as tool calls and resource reads. |
| [experimental-ext-variants](https://github.com/modelcontextprotocol/experimental-ext-variants) | Lets a server expose several variants of itself for a client to choose from. |
| [experimental-ext-tool-annotations](https://github.com/modelcontextprotocol/experimental-ext-tool-annotations) | Draft tool annotations for action metadata and trust. |
| [experimental-ext-file-uploads](https://github.com/modelcontextprotocol/experimental-ext-file-uploads) | Moving files between a client and a tool out of band. |
| [experimental-ext-filesystems](https://github.com/modelcontextprotocol/experimental-ext-filesystems) | Operations on Resources beyond a single read, such as listing, search, and writes. |

### Ground Rules

* Every Experimental extension must be associated with a Working Group or Interest Group
* An `experimental-ext-` repository must clearly indicate its experimental status (e.g., in the README), and so must the names of its published packages
* Implementers should pin to a tag or commit, because two revisions of an Experimental extension need not be compatible
* [Core Maintainers](/community/contributor-ladder#core-maintainer) retain oversight of Experimental extensions, including the ability to archive or remove them

## Creating Extensions

1. **Prototype**: Add the extension under `specification/experimental/` in an `ext-` repository, or create an `experimental-ext-` repository.
2. **Propose Beta**: Create a SEP in the main MCP repository using the [standard SEP guidelines](/community/sep-guidelines) with type **Extensions Track**. State whether the extension is intended to become Stable or to be promoted to Core.
3. **Implement**: Build at least one reference implementation in an official SDK. This is required before the SEP can be reviewed.
4. **Review**: [Core Maintainers](/community/contributor-ladder#core-maintainer) review the SEP and have final authority over inclusion.
5. **Publish**: Once the SEP is accepted, open a PR that moves the extension to `specification/beta/` in an `ext-` repository. A Core Maintainer approves the move.
6. **Gather evidence**: During Beta, keep a public list of known implementations and the feedback received from them.
7. **Stabilize or promote**: A second Extensions Track SEP moves the extension to Stable. It needs two independent, interoperating implementations (one client-side, one server-side) and a [conformance scenario](/community/sep-guidelines#conformance-test-requirement). Alternatively, a Standards Track SEP promotes the extension into the core specification.

### Requirements

* Extension specifications must use RFC 2119 language (MUST, SHOULD, MAY)
* Extensions must have an associated Working Group or Interest Group, and at least one Extension Maintainer listed in the repository's `MAINTAINERS.md`

### SDK Implementation

SDKs can implement extensions, but doing so is not required for protocol conformance. SDK maintainers have full autonomy over which extensions they support, and an SDK that supports extensions should list them in its documentation.

> [!NOTE]
>
> Extensions are always disabled by default and require explicit opt-in from the developer, at every stage.
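
One way an SDK might enforce opt-in is to keep the extensions it implements separate from the ones the developer has enabled, and advertise only the latter. The `ExtensionRegistry` class below is a hypothetical sketch, not the API of any official SDK.

```python
from typing import Any, Dict, Iterable, Optional


class ExtensionRegistry:
    """Hypothetical SDK component: nothing is advertised until enabled."""

    def __init__(self, supported: Iterable[str]) -> None:
        self._supported = frozenset(supported)  # what the SDK implements
        self._enabled: Dict[str, Dict[str, Any]] = {}  # what the developer chose

    def enable(self, identifier: str, settings: Optional[Dict[str, Any]] = None) -> None:
        """Explicit opt-in; rejects extensions the SDK does not implement."""
        if identifier not in self._supported:
            raise ValueError(f"unsupported extension: {identifier}")
        self._enabled[identifier] = dict(settings or {})

    def capabilities(self) -> Dict[str, Any]:
        """Capability fragment that lists only the enabled extensions."""
        return {"extensions": dict(self._enabled)} if self._enabled else {}


registry = ExtensionRegistry(["com.example/my-extension"])
print(registry.capabilities())  # {}
registry.enable("com.example/my-extension")
print(registry.capabilities())  # {'extensions': {'com.example/my-extension': {}}}
```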

### Evolution

Changes to an extension are approved by its Extension Maintainers and don't require Core Maintainer review. The one exception is a stage change, which a Core Maintainer approves. What may change depends on the stage:

* **Experimental**: anything, at any time.
* **Beta**: prefer additive changes, such as new optional fields or capability flags in the settings object. Breaking changes are allowed but should be rare and batched, announced in the Working Group or Interest Group first, and recorded in a changelog.
* **Stable**: published as revisions keyed to core protocol revisions, such as `specification/stable/<name>/2026-07-28/`. A published revision is immutable. Changes accumulate in a `draft/` directory and take effect only with a new core protocol revision. The behavior of the extension for a pair of peers is the behavior defined for the protocol revision they negotiate.

Breaking changes keep the extension's identifier. A new identifier (e.g., `io.modelcontextprotocol/my-extension-v2`) is used only when old and new behavior must coexist under one protocol revision.
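
For a Stable extension, this suggests selecting behavior by the negotiated protocol revision rather than by identifier. In this sketch, the handlers, the renamed field, and the `2099-01-01` revision are all hypothetical.

```python
from typing import Callable, Dict, Optional

Handler = Callable[[str], Dict[str, str]]


def describe_initial(item: str) -> Dict[str, str]:
    """Hypothetical behavior published for protocol revision 2026-07-28."""
    return {"name": item}


def describe_renamed(item: str) -> Dict[str, str]:
    """Hypothetical later behavior that renames `name` to `title`."""
    return {"title": item}


# One extension identifier, one fixed behavior per protocol revision.
HANDLERS: Dict[str, Handler] = {
    "2026-07-28": describe_initial,
    "2099-01-01": describe_renamed,  # hypothetical future revision
}


def behavior_for(negotiated_revision: str) -> Optional[Handler]:
    """Return the handler for the negotiated revision, or None if there is none."""
    return HANDLERS.get(negotiated_revision)
```

Because the lookup key is the protocol revision, peers that negotiated `2026-07-28` keep seeing `name` even after the later behavior is published.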

An Experimental or Beta extension that makes a breaking change should add or increment a `revision` string in its settings object, so that peers can detect a mismatch. An absent `revision` means the initial revision, and a peer that receives a `revision` it does not know should not enable the extension.
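
A minimal sketch of that check, assuming a peer that understands the initial revision and a hypothetical revision `"2"` (the `should_enable` helper is also hypothetical):

```python
from typing import Any, Dict, Optional

# None stands for the initial revision (no `revision` key); "2" is hypothetical.
KNOWN_REVISIONS = (None, "2")


def should_enable(peer_settings: Optional[Dict[str, Any]]) -> bool:
    """Hypothetical helper: enable only if the peer's revision is known."""
    if peer_settings is None:
        return False  # the peer did not advertise the extension
    return peer_settings.get("revision") in KNOWN_REVISIONS


print(should_enable({}))                 # True
print(should_enable({"revision": "3"}))  # False
```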

A **breaking change** is any modification that would cause existing implementations to fail or behave incorrectly, including:

* Removing or renaming fields
* Changing field types
* Altering the semantics of existing behavior
* Adding new required fields
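
Three of these categories can be detected mechanically. The sketch below assumes the fields are described with JSON Schema style `properties` and `required` keys, and compares only the top level. The helper and field names are hypothetical.

```python
from typing import Any, Dict, List


def breaking_changes(old: Dict[str, Any], new: Dict[str, Any]) -> List[str]:
    """Hypothetical helper: list structural breaks between two object schemas."""
    # Assumption: JSON Schema style `properties` and `required`, top level only.
    old_props = old.get("properties", {})
    new_props = new.get("properties", {})
    found = []
    for name, spec in old_props.items():
        if name not in new_props:
            found.append(f"removed or renamed: {name}")
        elif spec.get("type") != new_props[name].get("type"):
            found.append(f"type changed: {name}")
    # Covers both new required fields and optional fields that became required.
    newly_required = set(new.get("required", [])) - set(old.get("required", []))
    found.extend(f"newly required: {name}" for name in sorted(newly_required))
    return found


before = {"properties": {"limit": {"type": "integer"}}}
after = {
    "properties": {"limit": {"type": "string"}, "mode": {"type": "string"}},
    "required": ["mode"],
}
print(breaking_changes(before, after))
# ['type changed: limit', 'newly required: mode']
```

A change to the semantics of existing behavior leaves the schema untouched, so it still needs human review.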

### Promotion to Core

When a Standards Track SEP promotes an extension into the core specification in protocol revision R, the feature is core behavior for requests that declare R or later, whether or not the extension is advertised. For earlier revisions, the extension's final revision still applies, so a client that supports earlier revisions should keep advertising the extension. The extension's specification moves to `specification/archived/` once R is released.
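
The rule can be sketched as follows. The `feature_active` helper and the `2099-01-01` value for R are hypothetical. Revisions are `YYYY-MM-DD` strings, and before R the extension's final revision applies, with the extension treated as unsupported when the other side's capabilities omit it.

```python
def feature_active(
    declared_revision: str,
    promoted_in: str,
    client_advertises: bool,
    server_advertises: bool,
) -> bool:
    """Hypothetical helper: is a promoted feature available for this request?"""
    # YYYY-MM-DD strings compare correctly in lexicographic order.
    if declared_revision >= promoted_in:
        return True  # core behavior, whether or not the extension is advertised
    # Earlier revisions: the extension is unsupported if either peer omits it.
    return client_advertises and server_advertises


R = "2099-01-01"  # hypothetical promotion revision
print(feature_active(R, R, False, False))            # True
print(feature_active("2026-07-28", R, False, True))  # False
```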

## Negotiation

Clients and servers advertise extension support in the `extensions` field of their respective capability declarations.

The examples below apply to protocol version `2026-07-28` and later. For `2025-11-25` and earlier, see [Initialization-Based Versions](#initialization-based-versions).

### Client Capabilities

Clients advertise extension support in `_meta["io.modelcontextprotocol/clientCapabilities"]` within each request:

```json
{
  "jsonrpc": "2.0",
  "id": 1,
  "method": "tools/call",
  "params": {
    "name": "get_weather",
    "arguments": {
      "location": "New York"
    },
    "_meta": {
      "io.modelcontextprotocol/protocolVersion": "2026-07-28",
      "io.modelcontextprotocol/clientCapabilities": {
        "extensions": {
          "io.modelcontextprotocol/ui": {
            "mimeTypes": ["text/html;profile=mcp-app"]
          }
        }
      },
      "io.modelcontextprotocol/clientInfo": {
        "name": "ExampleClient",
        "version": "1.0.0"
      }
    }
  }
}
```
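
Because the capabilities travel with each request, a server would typically read them per request. A minimal sketch, assuming the request has already been parsed into a dictionary (the `client_extensions` helper is hypothetical):

```python
from typing import Any, Dict

CLIENT_CAPABILITIES_KEY = "io.modelcontextprotocol/clientCapabilities"


def client_extensions(request: Dict[str, Any]) -> Dict[str, Any]:
    """Hypothetical helper: extensions advertised in this request's `_meta`."""
    meta = request.get("params", {}).get("_meta", {})
    # A missing level at any depth means no extensions were advertised.
    return meta.get(CLIENT_CAPABILITIES_KEY, {}).get("extensions", {})


request = {
    "method": "tools/call",
    "params": {
        "name": "get_weather",
        "_meta": {
            CLIENT_CAPABILITIES_KEY: {
                "extensions": {
                    "io.modelcontextprotocol/ui": {
                        "mimeTypes": ["text/html;profile=mcp-app"]
                    }
                }
            }
        },
    },
}
print("io.modelcontextprotocol/ui" in client_extensions(request))  # True
```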

### Server Capabilities

Servers advertise extension support in the `server/discover` response:

```json
{
  "jsonrpc": "2.0",
  "id": 1,
  "result": {
    "resultType": "complete",
    "supportedVersions": ["2026-07-28"],
    "capabilities": {
      "tools": {},
      "extensions": {
        "io.modelcontextprotocol/ui": {}
      }
    },
    "_meta": {
      "io.modelcontextprotocol/serverInfo": {
        "name": "ExampleServer",
        "version": "1.0.0"
      }
    },
    "ttlMs": 3600000,
    "cacheScope": "public"
  }
}
```

Each extension specifies the schema of its settings object; an empty object indicates no settings.
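
A client could then compare its own extensions with the ones in the `server/discover` result. This sketch, with a hypothetical `shared_extensions` helper, tests for the presence of the key rather than its value, since an empty settings object still means the extension is supported.

```python
from typing import Any, Dict


def shared_extensions(
    client_extensions: Dict[str, Any], discover_result: Dict[str, Any]
) -> Dict[str, Dict[str, Any]]:
    """Hypothetical helper: extensions both sides advertise, with their settings."""
    server_extensions = discover_result.get("capabilities", {}).get("extensions", {})
    return {
        identifier: {"client": settings, "server": server_extensions[identifier]}
        for identifier, settings in client_extensions.items()
        # Membership check: `{}` is falsy but still signals support.
        if identifier in server_extensions
    }


client = {
    "io.modelcontextprotocol/ui": {"mimeTypes": ["text/html;profile=mcp-app"]},
    "com.example/my-extension": {},
}
result = {"capabilities": {"tools": {}, "extensions": {"io.modelcontextprotocol/ui": {}}}}
print(list(shared_extensions(client, result)))  # ['io.modelcontextprotocol/ui']
```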

### Initialization-Based Versions

Extensions became an official part of the protocol in version `2026-07-28`. Before that, many SDKs, clients, and servers already negotiated extensions on `2025-11-25` and earlier during the [`initialize` handshake](/specification/2025-11-25/basic/lifecycle#initialization), using `params.capabilities.extensions` in the request and `result.capabilities.extensions` in the response. The extension identifiers and settings objects follow the same rules as above.

> [!NOTE]
>
> The `extensions` field is not part of the published schemas for these protocol versions, and supporting it is not required for conformance. SDKs that can carry `capabilities.extensions` through `initialize` are encouraged to do so, so that extensions work consistently across protocol versions. Check that your SDK can send and receive this field, and that the extension supports the negotiated protocol version. If the other side's capabilities omit `extensions`, or omit a given extension, treat that extension as unsupported and follow [Graceful Degradation](#graceful-degradation).

**Client request**

Clients advertise extension support in the `initialize` request:

```json
{
  "jsonrpc": "2.0",
  "id": 1,
  "method": "initialize",
  "params": {
    "protocolVersion": "2025-11-25",
    "capabilities": {
      "elicitation": {},
      "extensions": {
        "io.modelcontextprotocol/ui": {
          "mimeTypes": ["text/html;profile=mcp-app"]
        }
      }
    },
    "clientInfo": {
      "name": "ExampleClient",
      "version": "1.0.0"
    }
  }
}
```

**Server response**

Servers advertise extension support in the `initialize` response:

```json
{
  "jsonrpc": "2.0",
  "id": 1,
  "result": {
    "protocolVersion": "2025-11-25",
    "capabilities": {
      "tools": {},
      "extensions": {
        "io.modelcontextprotocol/ui": {}
      }
    },
    "serverInfo": {
      "name": "ExampleServer",
      "version": "1.0.0"
    }
  }
}
```
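
Since the `extensions` field is optional on these versions, code that reads it should treat its absence as "unsupported". A minimal sketch that handles either side of the handshake, using a hypothetical `peer_supports` helper on already parsed messages:

```python
from typing import Any, Dict


def peer_supports(message: Dict[str, Any], identifier: str) -> bool:
    """Hypothetical helper: does this `initialize` message advertise the extension?"""
    # Requests carry capabilities in `params`, responses carry them in `result`.
    body = message.get("params") or message.get("result") or {}
    extensions = body.get("capabilities", {}).get("extensions", {})
    return identifier in extensions


UI = "io.modelcontextprotocol/ui"
with_ui = {"id": 1, "result": {"capabilities": {"tools": {}, "extensions": {UI: {}}}}}
without_field = {"id": 1, "result": {"capabilities": {"tools": {}}}}
print(peer_supports(with_ui, UI))        # True
print(peer_supports(without_field, UI))  # False
```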

### Graceful Degradation

If one side supports an extension and the other doesn't, the supporting side must either fall back to core protocol behavior or, if the extension is mandatory, reject the request with an appropriate error.

It's good practice to document the expected fallback behavior in your extension. For example, a server offering UI-enhanced tools should still return meaningful text content for clients that don't support the UI extension. In contrast, a server that requires a specific authentication extension can reject connections from clients that don't support it.
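
Both paths can be sketched in one tool handler. The `com.example/*` identifiers, the `_meta` payload, and the exception type are hypothetical stand-ins, and the returned dictionary is only a fragment of a tool result.

```python
from typing import Any, Dict

OPTIONAL_UI = "com.example/widgets"  # hypothetical optional extension
REQUIRED_AUTH = "com.example/sso"    # hypothetical mandatory extension


class MissingExtensionError(Exception):
    """Hypothetical error; a real server would map it to a protocol error."""


def handle_weather(client_extensions: Dict[str, Any]) -> Dict[str, Any]:
    """Reject when a mandatory extension is missing, degrade when optional."""
    if REQUIRED_AUTH not in client_extensions:
        raise MissingExtensionError(REQUIRED_AUTH)
    # Text content is always returned, so clients without the UI still get an answer.
    result: Dict[str, Any] = {"content": [{"type": "text", "text": "Sunny"}]}
    if OPTIONAL_UI in client_extensions:
        # Hypothetical payload, added only when the client can use it.
        result["_meta"] = {OPTIONAL_UI: {"widget": "forecast-card"}}
    return result
```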